<!-- Copyright 2026 Anthropic PBC -->
<!-- SPDX-License-Identifier: Apache-2.0 -->

# Postmortem: INC-2005 silent coverage loss (FICTIONAL)

Pipelines stayed green for 3 days while 9% of tests silently stopped
running. The loss was detected only when a developer noticed it.
Action items: track the executed-test count (done, 06-01); consider
alerting when that count drops (open).
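
A minimal sketch of how the two action items could fit together: count
the tests that actually ran, then flag a run whose count falls too far
below a baseline. It assumes JUnit-style XML reports, a baseline taken
from a previous known-good run, and a 5% threshold. These choices and
the names `executed_count`, `count_dropped`, and `DROP_THRESHOLD` are
hypothetical and do not describe the tracking shipped on 06-01.

```python
import xml.etree.ElementTree as ET

# Assumption: 5% is an illustrative threshold, not a value from the incident.
DROP_THRESHOLD = 0.05


def executed_count(junit_xml: str) -> int:
    """Hypothetical helper: count test cases that ran (were not skipped).

    Assumes a JUnit-style report in which each test is a <testcase> and a
    skipped test has a <skipped> child. Failed tests still count as run.
    """
    root = ET.fromstring(junit_xml)
    return sum(
        1 for case in root.iter("testcase") if case.find("skipped") is None
    )


def count_dropped(
    baseline: int, current: int, threshold: float = DROP_THRESHOLD
) -> bool:
    """Hypothetical helper: True if the count fell by more than threshold."""
    if baseline <= 0:
        # Without a usable baseline there is nothing to compare against.
        return False
    return (baseline - current) / baseline > threshold
```

With made-up counts matching the incident's 9% loss,
`count_dropped(1000, 910)` returns `True`. The check compares counts
rather than pass/fail status because a test that never runs cannot fail,
so it cannot turn a pipeline red.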
