<!-- Copyright 2026 Anthropic PBC -->
<!-- SPDX-License-Identifier: Apache-2.0 -->

# Postmortem: INC-2037 canary skipped (FICTIONAL)

A pipeline bug skipped the canary stage, so a bad build rolled out widely.
The gate was fixed and a canary-required check was added. Kai was the owner;
release-eng reviewed.
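
A minimal sketch of what a canary-required check could look like, assuming the
pipeline records one result per stage. The names `StageResult` and
`may_go_wide`, the `"canary"` key, and the three outcomes are hypothetical, not
taken from the actual pipeline.

```python
from enum import Enum
from typing import Mapping


class StageResult(Enum):
    """Hypothetical outcomes a pipeline might record for a stage."""

    PASSED = "passed"
    FAILED = "failed"
    SKIPPED = "skipped"


def may_go_wide(results: Mapping[str, StageResult]) -> bool:
    """Hypothetical gate: allow a wide rollout only after a passing canary."""
    # Assumption: the canary stage is recorded under the key "canary".
    # A missing entry yields None, so it blocks just like FAILED or SKIPPED.
    return results.get("canary") is StageResult.PASSED


print(may_go_wide({"canary": StageResult.PASSED}))   # True
print(may_go_wide({"canary": StageResult.SKIPPED}))  # False
print(may_go_wide({}))                               # False
```

The sketch fails closed: it requires an explicit pass. A gate that only tested
for "did not fail" would let a skipped canary through.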
