<!-- Copyright 2026 Anthropic PBC -->
<!-- SPDX-License-Identifier: Apache-2.0 -->

# #releases feed (FICTIONAL — test fixture, excerpt)

[2026-05-16 21:55] deploy: merge-coordinator v2.31 → prod
[2026-05-17 16:10] release r-4412 → prod           # onset of INC-2030 errors 16:12; alert 16:52
[2026-05-23 11:02] config: skip-filter rules updated (PR #8811)
[2026-05-30 09:40] deploy: merge-coordinator v2.32 → prod
[2026-06-17 23:30] node image bump: gpu-pool → v2026.06c
[2026-06-28 12:44] forward-fix for PR #8804 merged (build green)
[2026-06-29 08:15] deploy: merge-coordinator v2.33 → prod
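
The inline note on the r-4412 entry implies two intervals: release to error onset, and onset to alert. A minimal sketch of that arithmetic, assuming the 16:12 and 16:52 times fall on the same date and in the same time zone as the 16:10 release (the feed states neither). The helper `minutes_between` is hypothetical.

```python
from datetime import datetime

FMT = "%Y-%m-%d %H:%M"  # matches the bracketed timestamps in the feed

release = datetime.strptime("2026-05-17 16:10", FMT)  # r-4412 entry
# Assumption: onset and alert share the release's date and time zone.
onset = datetime.strptime("2026-05-17 16:12", FMT)
alert = datetime.strptime("2026-05-17 16:52", FMT)


def minutes_between(start: datetime, end: datetime) -> int:
    """Hypothetical helper: whole minutes elapsed from start to end."""
    return int((end - start).total_seconds() // 60)


release_to_onset = minutes_between(release, onset)
onset_to_alert = minutes_between(onset, alert)
print(release_to_onset, onset_to_alert)  # prints "2 40"
```

The short gap shows only that the errors began soon after r-4412; timing alone does not establish that the release caused INC-2030.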
