<!-- Copyright 2026 Anthropic PBC -->
<!-- SPDX-License-Identifier: Apache-2.0 -->

# INC-2001 — 2026-05-04 (FICTIONAL — test fixture)

**Jordan Lee** [2026-05-04 02:17]: my PR deleted a test on purpose and CI still passed; something is silently skipping tests. no alert fired that I can see. @ci-oncall
**Priya Shah** [2026-05-04]: on it. 👀
**Priya Shah**: first guess: runner capacity? — no, `runner.available` flat; moving on.
**Priya Shah**: scoping — failure rate by pipeline for 6h vs yesterday: `sum(ci.test.failures) by (pipeline)`.
**Priya Shah**: timeline check: releases feed + merges to `ci/` paths in the last 2h.
**Priya Shah**: pulled one full failure log from the log store — reading it honestly, not just the summary.
**Priya Shah**: root cause: skip-filter config over-matched after lint rule change; executed-test count dropped.
**Priya Shah**: fix: reverted filter change; count recovered. @Jordan can you do the revert?
**Priya Shah** [+34m]: metrics back to baseline. resolving. ✅
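
The thread doesn't show the actual skip-filter config, so here is a minimal sketch of the failure mode it describes, assuming the filter is a regex matched against test paths. An over-broad pattern skips extra tests without producing any failure, so the executed-test count is the signal that moves. The test paths, both patterns, the helpers `executed` and `count_dropped`, and the 10% tolerance are all hypothetical.

```python
import re

# Hypothetical test paths, not taken from the incident.
TESTS = [
    "tests/lint/test_rules.py",
    "tests/api/test_lint_report.py",
    "tests/api/test_auth.py",
    "tests/ui/test_splinter.py",
]


def executed(tests, skip_pattern):
    """Return the tests that would still run (assumes a regex skip filter)."""
    skip = re.compile(skip_pattern)
    return [t for t in tests if not skip.search(t)]


def count_dropped(baseline, current, tolerance=0.1):
    """True if the count fell more than `tolerance` (assumed 10%) below baseline."""
    return current < baseline * (1 - tolerance)


# Hypothetical intended filter: anchored, skips only the tests/lint/ directory.
before = executed(TESTS, r"^tests/lint/")
# Hypothetical over-matching filter: skips any path containing "lint".
after = executed(TESTS, r"lint")

print(len(before), len(after))                 # 3 1
print(count_dropped(len(before), len(after)))  # True
```

A skipped test can't fail, so a failure metric like `ci.test.failures` would not rise in this scenario; comparing the executed count against a baseline is one way to catch it.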
