<!-- Copyright 2026 Anthropic PBC -->
<!-- SPDX-License-Identifier: Apache-2.0 -->

# INC-2002 — 2026-05-07 (FICTIONAL — test fixture)

**alerts-bot** [2026-05-07 12:24] 🔔 `ci-failure-rate` firing — see #ci-alerts.
**Priya Shah** [2026-05-07]: on it. 👀
**Priya Shah**: scoping — failure rate by pipeline for 6h vs yesterday: `sum(ci.test.failures) by (pipeline)`.
**Priya Shah**: timeline check: releases feed + merges to `ci/` paths in the last 2h.
**Priya Shah**: pulled one full failure log from the log store — reading it honestly, not just the summary.
**Priya Shah**: root cause: runner image update broke env var; failures across all pipelines.
**Priya Shah**: fix: pinned previous image.
**Priya Shah** [+41m]: metrics back to baseline. resolving. ✅
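
rough sketch of the scoping and timeline steps in this thread, not the tooling actually used. only the 6h window, the 2h window, and the `ci/` prefix come from the thread. the function names, the tuple shapes, the 2x threshold, and reading "vs yesterday" as the same 6h window 24h earlier are all assumptions.

```python
from collections import Counter
from datetime import datetime, timedelta


# hypothetical helper; assumes failures is a list of (timestamp, pipeline) tuples
def failures_by_pipeline(failures, end, window=timedelta(hours=6)):
    """Count failures per pipeline in the interval (end - window, end]."""
    start = end - window
    return Counter(pipeline for ts, pipeline in failures if start < ts <= end)


# hypothetical helper; the 2x factor is an assumed threshold
def elevated_pipelines(failures, now: datetime, factor=2.0):
    """List pipelines whose last-6h count exceeds factor times yesterday's."""
    current = failures_by_pipeline(failures, now)
    # assumption: "yesterday" means the same window shifted back 24h
    baseline = failures_by_pipeline(failures, now - timedelta(days=1))
    # floor the baseline at 1 so a stray failure on a quiet pipeline is not flagged
    return sorted(
        pipeline
        for pipeline, count in current.items()
        if count > factor * max(baseline[pipeline], 1)
    )


# hypothetical helper; assumes changes is a list of (timestamp, kind, paths)
# tuples where kind is "release" or "merge"
def suspect_changes(changes, now: datetime, window=timedelta(hours=2)):
    """Keep recent releases, plus recent merges that touch ci/ paths."""
    start = now - window
    return [
        (ts, kind, paths)
        for ts, kind, paths in changes
        if start < ts <= now
        and (kind == "release" or any(p.startswith("ci/") for p in paths))
    ]
```

if `elevated_pipelines` returns every pipeline, that hints at something shared (like the runner image) rather than one pipeline's tests, and `suspect_changes` narrows down which recent change to look at first.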
