<!-- Copyright 2026 Anthropic PBC -->
<!-- SPDX-License-Identifier: Apache-2.0 -->

# INC-2003 — 2026-05-12 (FICTIONAL — test fixture)

**alerts-bot** [2026-05-12 08:31] 🔔 `ci-flaky-test` firing — see #ci-alerts.
**Dan Kovac** [2026-05-12]: on it. 👀
**Dan Kovac**: scoping — failure rate by pipeline for 6h vs yesterday: `sum(ci.test.failures) by (pipeline)`.
**Dan Kovac**: timeline check — releases feed + merges to ci/ paths in the last 2h.
**Dan Kovac**: pulled one full failure log from the log store — reading it honestly, not just the summary.
**Dan Kovac**: root cause: single test flaking on spot runners; resource contention.
**Dan Kovac**: fix: temp skip with expiry; routed to owner.
**Dan Kovac** [+25m]: metrics back to baseline. resolving. ✅
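
The scoping and timeline steps in the thread could look roughly like this minimal sketch. It assumes failures and merges are available as plain tuples and that "yesterday" means the same 6h window shifted back 24h. The function names, pipeline names, merge IDs, and sample data are all hypothetical, and the releases feed is left out.

```python
from collections import Counter
from datetime import datetime, timedelta


def failures_by_pipeline(events, end, window=timedelta(hours=6)):
    """Count (timestamp, pipeline) failure events in (end - window, end]."""
    start = end - window
    return Counter(pipeline for ts, pipeline in events if start < ts <= end)


def compare_to_yesterday(events, now):
    """Map each pipeline to (current count, baseline count)."""
    current = failures_by_pipeline(events, now)
    # Assumption: the baseline is the same 6h window, 24h earlier.
    baseline = failures_by_pipeline(events, now - timedelta(days=1))
    pipelines = sorted(current.keys() | baseline.keys())
    return {p: (current[p], baseline[p]) for p in pipelines}


def recent_ci_merges(merges, now, window=timedelta(hours=2)):
    """Return IDs of (timestamp, id, paths) merges that touched ci/ recently."""
    start = now - window
    return [
        merge_id
        for ts, merge_id, paths in merges
        if start < ts <= now and any(p.startswith("ci/") for p in paths)
    ]


# Hypothetical sample data, not taken from the incident.
now = datetime(2026, 5, 12, 8, 31)
events = [
    (datetime(2026, 5, 12, 7, 0), "pipeline-a"),
    (datetime(2026, 5, 12, 8, 0), "pipeline-a"),
    (datetime(2026, 5, 11, 8, 0), "pipeline-a"),
    (datetime(2026, 5, 11, 5, 0), "pipeline-b"),
]
merges = [
    (datetime(2026, 5, 12, 7, 45), "merge-1", ["ci/runner.yml"]),
    (datetime(2026, 5, 12, 8, 10), "merge-2", ["src/app.py"]),
    (datetime(2026, 5, 12, 5, 0), "merge-3", ["ci/cache.yml"]),
]

print(compare_to_yesterday(events, now))
# {'pipeline-a': (2, 1), 'pipeline-b': (0, 1)}
print(recent_ci_merges(merges, now))
# ['merge-1']
```

Like the query in the thread, this sums failures, so it compares counts. A true failure rate would also need the number of runs per pipeline in each window.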

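One way a temp skip with an expiry might be wired up, as a sketch assuming a Python `unittest` suite (the thread does not name the test framework). The `skip_until` helper, the test name, the expiry date, and the owner string are hypothetical.

```python
import unittest
from datetime import date


def skip_until(expiry, owner, today=None):
    """Hypothetical helper: skip a test through `expiry`, then run it again."""
    today = today or date.today()

    def decorator(test):
        if today <= expiry:
            # The owner goes in the skip reason so it is recorded with the skip.
            reason = f"flaky; skipped through {expiry}; owner: {owner}"
            return unittest.skip(reason)(test)
        # Past the expiry, the test is returned unchanged and runs normally.
        return test

    return decorator


class ExampleTest(unittest.TestCase):
    # Assumption: the date, owner, and test body are placeholders.
    @skip_until(date(2026, 5, 26), owner="example-team")
    def test_flaky_on_spot_runners(self):
        self.assertEqual(1 + 1, 2)
```

The expiry keeps the skip from becoming permanent: if the contention is still unfixed after that date, the test runs again and can resume failing in CI.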