<!-- Copyright 2026 Anthropic PBC -->
<!-- SPDX-License-Identifier: Apache-2.0 -->

# INC-2004 — 2026-05-18 (FICTIONAL — test fixture)

**Jordan Lee** [2026-05-18 14:38]: half the integration tests didn't run on my branch after the regex change; pipelines all green. no alert fired that I can see. @ci-oncall
**Priya Shah** [2026-05-18]: on it. 👀
**Priya Shah**: scoping — failure rate by pipeline for 6h vs yesterday: `sum(ci.test.failures) by (pipeline)`.
**Priya Shah**: timeline check — releases feed + merges to ci/ paths in the last 2h.
**Priya Shah**: pulled one full failure log from the log store — reading it honestly, not just the summary.
**Priya Shah**: root cause: skip-filter over-match again (regex touched).
**Priya Shah**: fix: revert; count recovered. @Jordan can you do the revert?
**Priya Shah** [+22m]: metrics back to baseline. resolving. ✅
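
A minimal sketch of how a skip-filter over-match can drop half the tests without producing a failure. The thread doesn't show the real regex or filter, so the test names, both patterns, the `select_tests` and `count_dropped` helpers, and the 0.9 threshold are all hypothetical.

```python
import re

# Hypothetical test names; only the first is meant to be skipped.
TESTS = [
    "integration/test_slow_export",
    "integration/test_slowlog_parser",
    "integration/test_slowdown_alert",
    "integration/test_login",
    "integration/test_checkout",
]

# Hypothetical patterns: dropping the trailing "_" widens the match.
NARROW_SKIP = r"test_slow_"
BROAD_SKIP = r"test_slow"


def select_tests(tests, skip_pattern):
    """Hypothetical filter: keep the tests the skip pattern does not match."""
    skip = re.compile(skip_pattern)
    return [t for t in tests if not skip.search(t)]


def count_dropped(ran, baseline, min_ratio=0.9):
    """Hypothetical check: True if fewer than min_ratio of baseline tests ran."""
    return ran < baseline * min_ratio


baseline = len(select_tests(TESTS, NARROW_SKIP))
ran = len(select_tests(TESTS, BROAD_SKIP))
print(baseline, ran)                 # 4 2
print(count_dropped(ran, baseline))  # True
```

Under these assumptions, the over-matched tests never execute, so they add nothing to a failure count; comparing the number of tests run against a baseline is one way to surface the drop.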
