<!-- Copyright 2026 Anthropic PBC -->
<!-- SPDX-License-Identifier: Apache-2.0 -->

# INC-2005 — 2026-05-26 (FICTIONAL — test fixture)

**Jordan Lee** [2026-05-26 14:11]: weird, my PR is green but a test I broke on purpose didn't run?? @ci-oncall
**Priya Shah**: that's… not good. checking executed-test counts. no alert fired for this.
**Priya Shah**: confirmed: executed-count dropped 9% three days ago. green pipelines the whole time. this is a coverage gap, not a failure.
**Priya Shah**: cause: skip-filter change on 05-23 over-matched. reverting.
**Dan Kovac**: how did we not page on this?
**Priya Shah**: because nothing *failed*. we alert on failures, not on absence. we should track executed-count. adding it to the wishlist.
**Priya Shah** [+58m]: revert merged, count recovered. resolving. ✅ lesson: a green pipeline with a shrinking executed-test set is a coverage incident, not a quiet day.
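
The thread leaves executed-count tracking on the wishlist, so here is a minimal sketch of what such a check could look like, assuming each pipeline run reports how many tests it executed. The function name `executed_count_dropped`, the median baseline, the 5% threshold, and the sample counts are all hypothetical. Only the 9% drop comes from the incident.

```python
from statistics import median


def executed_count_dropped(history, current, max_drop=0.05):
    """Return True if `current` is more than `max_drop` below the baseline.

    Hypothetical helper: `history` holds executed-test counts from recent
    runs, and the 5% default for `max_drop` is an assumed threshold.
    Pass/fail status is ignored, so a green run can still trip the check.
    """
    if not history:
        return False  # no baseline yet, nothing to compare against
    baseline = median(history)  # one odd run barely moves a median
    if baseline <= 0:
        return False  # guard against dividing by zero
    return (baseline - current) / baseline > max_drop


# Hypothetical counts with a median of 1000, not data from the incident.
recent = [1000, 1002, 998, 1001, 1000]
print(executed_count_dropped(recent, 910))  # 9% drop, prints True
print(executed_count_dropped(recent, 990))  # 1% drop, prints False
```

One caveat with a rolling baseline: once more than half of `history` comes from runs after the drop, the median settles on the lower count and the check goes quiet. Keeping the alert open until someone acknowledges it, or pinning the baseline to a known-good run, would likely be safer.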
