<!-- Copyright 2026 Anthropic PBC -->
<!-- SPDX-License-Identifier: Apache-2.0 -->

# INC-2006 — 2026-06-02 (FICTIONAL — test fixture)

**alerts-bot** [2026-06-02 16:52] 🔔 `ci-failure-rate` firing — see #ci-alerts.
**Mel Ortiz** [2026-06-02]: on it. 👀
**Mel Ortiz**: scoping — failure rate by pipeline for 6h vs yesterday: `sum(ci.test.failures) by (pipeline)`.
**Mel Ortiz**: timeline check — releases feed + merges to ci/ paths in the last 2h.
**Mel Ortiz**: pulled one full failure log from the log store — reading it honestly, not just the summary.
**Mel Ortiz**: root cause: hermeticity bug: test read wall-clock, green local red CI.
**Mel Ortiz**: fix: routed to test owner.
**Mel Ortiz** [+30m]: metrics back to baseline. resolving. ✅
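
The thread doesn't show the failing test or the owner's patch, so here is a minimal sketch of how a wall-clock read can go green locally and red in CI, plus one common remedy (injecting the clock). Everything below is hypothetical: the `in_business_hours` rule, the helper names, the timestamps, and the assumption that the laptop and the CI runner differ by timezone.

```python
from datetime import datetime, timedelta, timezone
from typing import Callable

Clock = Callable[[], datetime]


def system_clock() -> datetime:
    """Read the host's wall clock in the host's local timezone."""
    return datetime.now().astimezone()


def fixed_clock(moment: datetime) -> Clock:
    """Hypothetical test helper: a clock that always returns `moment`."""
    return lambda: moment


def in_business_hours(clock: Clock = system_clock) -> bool:
    """Hypothetical code under test: True from 09:00 up to (not including) 17:00."""
    return 9 <= clock().hour < 17


def non_hermetic_check() -> None:
    # Outcome depends on when and where this runs, so it is not called here.
    assert in_business_hours()


def test_business_hours_hermetic() -> None:
    # Time is an explicit input, so the outcome is the same on every host.
    def at(hour: int) -> Clock:
        return fixed_clock(datetime(2026, 6, 2, hour, tzinfo=timezone.utc))

    assert in_business_hours(at(9))
    assert not in_business_hours(at(17))


# Assumption: one instant, seen by a CI runner on UTC and a laptop on UTC-7.
ci_now = datetime(2026, 6, 2, 17, 30, tzinfo=timezone.utc)
laptop_now = ci_now.astimezone(timezone(timedelta(hours=-7)))  # 10:30 local

print("laptop:", in_business_hours(fixed_clock(laptop_now)))  # laptop: True
print("ci:", in_business_hours(fixed_clock(ci_now)))  # ci: False
test_business_hours_hermetic()
```

Defaulting `clock` to the system clock leaves production callers unchanged while letting tests pin time, including boundary cases like 17:00.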
