<!-- Copyright 2026 Anthropic PBC -->
<!-- SPDX-License-Identifier: Apache-2.0 -->

# INC-2007 — 2026-06-06 (FICTIONAL — test fixture)

**alerts-bot** [2026-06-06 08:10] 🔔 `ci-flaky-test` firing — see #ci-alerts.
**Priya Shah** [2026-06-06]: on it. 👀
**Priya Shah**: scoping — failure rate by pipeline for 6h vs yesterday: `sum(ci.test.failures) by (pipeline)`.
**Priya Shah**: timeline check: releases feed + merges to `ci/` paths in the last 2h.
**Priya Shah**: pulled one full failure log from the log store — reading it honestly, not just the summary.
**Priya Shah**: root cause: flake cluster on one runner class.
**Priya Shah**: fix: skip + capacity note.
**Priya Shah** [+19m]: metrics back to baseline. resolving. ✅
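
A minimal sketch of the scoping and root-cause checks in the thread, assuming raw failure events are available in memory. It compares per-pipeline failures for the last 6h against yesterday, then checks whether one runner class accounts for most of them. The `Failure` record, the helper names, the 75% threshold, the sample data, and reading "yesterday" as the same 6h window 24h earlier are all hypothetical, not taken from the thread.

```python
from collections import Counter
from dataclasses import dataclass
from datetime import datetime, timedelta


@dataclass(frozen=True)
class Failure:
    """Hypothetical shape of one failed-test event."""
    at: datetime
    pipeline: str
    runner_class: str


def count_by(failures, key, end, window=timedelta(hours=6)):
    """Count failures in (end - window, end], grouped by attribute `key`."""
    start = end - window
    return Counter(getattr(f, key) for f in failures if start < f.at <= end)


def delta_vs_yesterday(failures, now):
    """Per-pipeline change in failure count vs the prior day's window."""
    today = count_by(failures, "pipeline", now)
    # Assumption: "yesterday" means the same 6h window, shifted back 24h.
    yesterday = count_by(failures, "pipeline", now - timedelta(days=1))
    # Counter returns 0 for missing keys, so one-sided pipelines still work.
    return {p: today[p] - yesterday[p] for p in today.keys() | yesterday.keys()}


def dominant_runner_class(failures, now, threshold=0.75):
    """Return the runner class holding >= threshold of recent failures, else None."""
    # Assumption: 0.75 is an arbitrary cutoff for calling something a cluster.
    counts = count_by(failures, "runner_class", now)
    if not counts:
        return None
    runner, n = counts.most_common(1)[0]
    return runner if n / sum(counts.values()) >= threshold else None


# Made-up sample data; pipeline and runner names are hypothetical.
now = datetime(2026, 6, 6, 8, 10)
recent = now - timedelta(hours=1)
prior = recent - timedelta(days=1)
events = [Failure(recent, "pipeline-a", "runner-x") for _ in range(4)] + [
    Failure(recent, "pipeline-b", "runner-y"),
    Failure(prior, "pipeline-a", "runner-y"),
    Failure(prior, "pipeline-b", "runner-y"),
]

print(sorted(delta_vs_yesterday(events, now).items()))  # [('pipeline-a', 3), ('pipeline-b', 0)]
print(dominant_runner_class(events, now))  # runner-x
```

These are raw counts, like the `sum(...)` query. A runner class that handles most jobs would dominate the count even when healthy, so dividing by total runs per class would make the check fairer.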
