<!-- Copyright 2026 Anthropic PBC -->
<!-- SPDX-License-Identifier: Apache-2.0 -->

# INC-2008 — 2026-06-11 (FICTIONAL — test fixture)

**alerts-bot** [2026-06-11 11:17] 🔔 `ci-failure-rate` firing — see #ci-alerts.
**Priya Shah** [2026-06-11]: on it. 👀
**Priya Shah**: scoping — failure rate by pipeline for 6h vs yesterday: `sum(ci.test.failures) by (pipeline)`.
**Priya Shah**: timeline check: releases feed + merges to `ci/` paths in the last 2h.
**Priya Shah**: pulled one full failure log from the log store — reading it honestly, not just the summary.
**Priya Shah**: root cause: shared fixture dependency bumped; failures across repos.
**Priya Shah**: fix: pinned dependency.
**Priya Shah** [+37m]: metrics back to baseline. resolving. ✅
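
The scoping step in the thread (`sum(ci.test.failures) by (pipeline)`, 6h vs yesterday) could look roughly like this minimal sketch. It assumes the metric can be exported as `(timestamp, pipeline, failures)` samples and that "yesterday" means the same 6h window shifted back 24h; the thread confirms neither. The function names are hypothetical.

```python
from collections import Counter
from datetime import datetime, timedelta

# Assumption: one sample is (timestamp, pipeline name, failures in that sample).
Sample = tuple[datetime, str, int]


def failures_by_pipeline(samples: list[Sample], start: datetime, end: datetime) -> Counter:
    """Hypothetical helper: sum failures per pipeline over [start, end)."""
    totals = Counter()
    for ts, pipeline, failures in samples:
        if start <= ts < end:
            totals[pipeline] += failures
    return totals


def compare_to_yesterday(
    samples: list[Sample], now: datetime, window: timedelta = timedelta(hours=6)
) -> dict[str, tuple[int, int]]:
    """Hypothetical helper: map each pipeline to (current, yesterday) totals."""
    current = failures_by_pipeline(samples, now - window, now)
    # Assumption: the baseline is the same window, 24h earlier.
    prior_end = now - timedelta(days=1)
    baseline = failures_by_pipeline(samples, prior_end - window, prior_end)
    # A Counter returns 0 for missing keys, so pipelines seen in only one window still show up.
    pipelines = sorted(current.keys() | baseline.keys())
    return {p: (current[p], baseline[p]) for p in pipelines}
```

A jump in one pipeline would suggest a local change, while a jump across many would hint at something shared, like the fixture dependency here. These are raw counts; a true rate would also need the number of runs per pipeline.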

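The timeline check in the thread (releases feed plus merges to `ci/` paths in the last 2h) might be sketched as merging both sources into one list of candidate changes. The record shapes, the repo-relative `ci/` prefix match, anchoring the window at the alert time, and the name `recent_changes` are all assumptions for illustration.

```python
from datetime import datetime, timedelta

# Assumed record shapes; the real feeds are not shown in the thread.
Release = tuple[datetime, str]           # (timestamp, release name)
Merge = tuple[datetime, str, list[str]]  # (timestamp, title, changed paths)


def recent_changes(
    releases: list[Release],
    merges: list[Merge],
    alert_time: datetime,
    lookback: timedelta = timedelta(hours=2),
) -> list[tuple[datetime, str, str]]:
    """Hypothetical helper: candidate changes before the alert, newest first."""
    # Assumption: the lookback window ends at the alert time.
    start = alert_time - lookback
    events = [
        (ts, "release", name)
        for ts, name in releases
        if start <= ts <= alert_time
    ]
    # Assumption: paths are repo-relative, so a prefix match finds ci/ changes.
    events += [
        (ts, "merge", title)
        for ts, title, paths in merges
        if start <= ts <= alert_time and any(p.startswith("ci/") for p in paths)
    ]
    # Tuples sort by timestamp first; reverse puts the latest change on top.
    return sorted(events, reverse=True)
```

Timing alone only narrows the suspects, so a full failure log is still needed to tie a specific change to the failures.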