<!-- Copyright 2026 Anthropic PBC -->
<!-- SPDX-License-Identifier: Apache-2.0 -->

# INC-2009 — 2026-06-17 (FICTIONAL — test fixture)

**Jordan Lee** [2026-06-17 02:24]: trunk build finished suspiciously fast; whole suites look skipped. no alert fired that I can see. @ci-oncall
**Dan Kovac** [2026-06-17]: on it. 👀
**Dan Kovac**: first guess: runner capacity? — no, `runner.available` flat; moving on.
**Dan Kovac**: scoping — failure rate by pipeline for 6h vs yesterday: `sum(ci.test.failures) by (pipeline)`.
**Dan Kovac**: timeline check: releases feed + merges to `ci/` paths in the last 2h.
**Dan Kovac**: pulled one full failure log from the log store — reading it honestly, not just the summary.
**Dan Kovac**: root cause: skip-filter over-match; third occurrence.
**Dan Kovac**: fix: revert. @Jordan can you do the revert?
**Dan Kovac** [+18m]: metrics back to baseline. resolving. ✅
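
The thread names a skip-filter over-match as the root cause but does not show the filter. A minimal sketch of one way this can happen, assuming the filter is an unanchored regex over suite names. The suite names, `SKIP_PATTERN`, `MAX_SKIP_RATIO`, and both helpers are hypothetical, not taken from the incident.

```python
import re

# Hypothetical suite names; the thread does not list the skipped suites.
SUITES = ["db", "db_migrations", "integration_db", "unit", "api"]

# Hypothetical filter, meant to skip only the suite named exactly "db".
SKIP_PATTERN = "db"

# Hypothetical threshold for flagging a build that skips too many suites.
MAX_SKIP_RATIO = 0.25


def skipped(suites, matcher):
    """Return the suites that matcher(SKIP_PATTERN, name) selects for skipping."""
    return [name for name in suites if matcher(SKIP_PATTERN, name)]


def too_many_skipped(skipped_suites, suites):
    """Return True when the skipped fraction exceeds MAX_SKIP_RATIO."""
    return len(skipped_suites) / len(suites) > MAX_SKIP_RATIO


# re.search matches anywhere in the name, so it over-matches.
over = skipped(SUITES, re.search)
# re.fullmatch requires the whole name to match the pattern.
exact = skipped(SUITES, re.fullmatch)

print(over, too_many_skipped(over, SUITES))
# ['db', 'db_migrations', 'integration_db'] True
print(exact, too_many_skipped(exact, SUITES))
# ['db'] False
```

A skipped suite reports no failures, so a failure count alone may not surface this kind of bug; a check on the skipped fraction is one signal that could.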
