<!-- Copyright 2026 Anthropic PBC -->
<!-- SPDX-License-Identifier: Apache-2.0 -->

# INC-2010 — 2026-06-22 (FICTIONAL — test fixture)

**alerts-bot** [2026-06-22 08:31] 🔔 `ci-flaky-test` firing — see #ci-alerts.
**Priya Shah** [2026-06-22]: on it. 👀
**Priya Shah**: scoping — failure rate by pipeline for 6h vs yesterday: `sum(ci.test.failures) by (pipeline)`.
**Priya Shah**: timeline check — releases feed + merges to ci/ paths in the last 2h.
**Priya Shah**: pulled one full failure log from the log store — reading it honestly, not just the summary.
**Priya Shah**: root cause: flaky auth test, issuer sandbox slow.
**Priya Shah**: fix: skip with expiry.
**Priya Shah** [+15m]: metrics back to baseline. resolving. ✅
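
The scoping query sums `ci.test.failures`, which only becomes a rate once it is divided by the number of runs. A minimal sketch of that comparison, assuming the metric is a plain count and per-pipeline run totals are available; the function names, pipeline names, and numbers are hypothetical placeholders, not incident data.

```python
def failure_rates(failures: dict[str, int], runs: dict[str, int]) -> dict[str, float]:
    """Hypothetical helper: failures / runs per pipeline, ignoring idle pipelines."""
    return {p: failures.get(p, 0) / n for p, n in runs.items() if n > 0}


def rate_deltas(current: dict[str, float], baseline: dict[str, float]) -> dict[str, float]:
    """Hypothetical helper: rate change for pipelines present in both windows."""
    return {p: rate - baseline[p] for p, rate in current.items() if p in baseline}


# Placeholder inputs (assumption): failure counts first, run counts second.
last_6h = failure_rates({"pipe-a": 10, "pipe-b": 4}, {"pipe-a": 40, "pipe-b": 32})
yesterday = failure_rates({"pipe-a": 5, "pipe-b": 2}, {"pipe-a": 40, "pipe-b": 16})

print(rate_deltas(last_6h, yesterday))  # {'pipe-a': 0.125, 'pipe-b': 0.0}
```

Both placeholder pipelines double their failure count, but only `pipe-a` got worse; `pipe-b` simply ran twice as often.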
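
The merge half of the timeline check could be scripted along these lines. This is a sketch assuming a git repository, checked out on its main branch, where changes land as merge commits; the thread does not say which tool was used, and both function names are hypothetical.

```python
import subprocess


def merge_log_command(path: str = "ci/", since: str = "2 hours ago") -> list[str]:
    """Hypothetical helper: git arguments for recent merges that changed `path`."""
    return [
        "git", "log",
        "--first-parent",  # follow the mainline only
        "--merges",        # assumption: changes land as merge commits
        f"--since={since}",
        "--oneline",
        "--", path,        # "--" separates the path from revisions
    ]


def recent_merges(repo_dir: str) -> list[str]:
    """Hypothetical helper: one line per matching merge; raises if git fails."""
    result = subprocess.run(
        merge_log_command(), cwd=repo_dir, capture_output=True, text=True, check=True
    )
    return result.stdout.splitlines()
```

In a repository that squash-merges or rebases, `--merges` would hide the relevant commits and should be dropped.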
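
One way to put an expiry on a skip is to make the skip conditional on the date, so the test starts running again by itself. A minimal sketch, assuming Python's `unittest`; the thread names no test framework, and `skip_until`, `skipped_on`, the test name, and the expiry date are hypothetical.

```python
import unittest
from datetime import date


def skip_until(expiry: date, reason: str, today: date):
    """Hypothetical helper: skip the decorated test while today is before expiry."""
    return unittest.skipIf(today < expiry, f"{reason} (expires {expiry.isoformat()})")


def skipped_on(today: date) -> int:
    """Hypothetical demo: run a stand-in test as of `today`, return the skip count."""

    class AuthTest(unittest.TestCase):
        # Assumption: the expiry date is made up for illustration.
        @skip_until(date(2026, 7, 6), "INC-2010: issuer sandbox slow", today)
        def test_issuer_auth(self):
            pass  # stand-in for the flaky auth test body

    result = unittest.TestResult()
    unittest.defaultTestLoader.loadTestsFromTestCase(AuthTest).run(result)
    return len(result.skipped)


print(skipped_on(date(2026, 6, 22)))  # 1: before expiry, the test is skipped
print(skipped_on(date(2026, 7, 6)))   # 0: on the expiry date, it runs again
```

A real suite would pass `date.today()`. The expiry matters because the skip removes the failures without addressing the slow sandbox; if nothing else changes, the flake can return on that date.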
