<!-- Copyright 2026 Anthropic PBC -->
<!-- SPDX-License-Identifier: Apache-2.0 -->

# INC-2011 — 2026-06-25 (FICTIONAL — test fixture)

**alerts-bot** [2026-06-25 14:38] 🔔 `ci-failure-rate` firing — see #ci-alerts.
**Priya Shah** [2026-06-25]: on it. 👀
**Priya Shah**: scoping — failure rate by pipeline for 6h vs yesterday: `sum(ci.test.failures) by (pipeline)`.
**Priya Shah**: timeline check: releases feed + merges to `ci/` paths in the last 2h.
**Priya Shah**: pulled one full failure log from the log store — reading it honestly, not just the summary.
**Priya Shah**: root cause: runner image update env regression (second time).
**Priya Shah**: fix: pin image.
**Priya Shah** [+26m]: metrics back to baseline. resolving. ✅
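
The scoping query in the thread sums failures per pipeline, which gives a count; comparing rates against yesterday also needs a run total. A minimal sketch of that comparison, assuming each window is available as `(pipeline, failures, runs)` samples. The sample shape, the run totals, the function names, the pipeline names, and all numbers are hypothetical, not data from this incident.

```python
from collections import defaultdict


def failure_rates(samples):
    """Hypothetical helper: failures / runs for each pipeline in one window."""
    failures = defaultdict(int)
    runs = defaultdict(int)
    # Assumed sample shape: (pipeline, failures, runs).
    for pipeline, failed, total in samples:
        failures[pipeline] += failed
        runs[pipeline] += total
    # Skip pipelines with no runs to avoid dividing by zero.
    return {p: failures[p] / runs[p] for p in runs if runs[p] > 0}


def rank_regressions(current, baseline):
    """Hypothetical helper: rate change per pipeline, largest increase first."""
    now = failure_rates(current)
    before = failure_rates(baseline)
    # Only pipelines that ran in both windows can be compared.
    deltas = [(p, now[p] - before[p]) for p in now.keys() & before.keys()]
    # Break ties by name so the order is deterministic.
    return sorted(deltas, key=lambda item: (-item[1], item[0]))


# Made-up names and numbers, for illustration only.
today = [("pipeline-a", 30, 100), ("pipeline-a", 20, 100), ("pipeline-b", 5, 100)]
yesterday = [("pipeline-a", 10, 200), ("pipeline-b", 5, 100)]

for name, delta in rank_regressions(today, yesterday):
    print(f"{name}: {delta * 100:+.1f} pp")
# pipeline-a: +20.0 pp
# pipeline-b: +0.0 pp
```

Dividing by runs keeps a pipeline that was merely busier than yesterday from looking like a regression.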

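The thread does not say how the image was pinned. One possible reading, assuming the runner image is a container image, is to reference it by content digest instead of by a mutable tag. A minimal sketch of a check for that; the function name, registry, image name, tags, and digest value are all hypothetical.

```python
import re

# Assumption: "pinned" means the reference ends in a sha256 content digest.
DIGEST_SUFFIX = re.compile(r"@sha256:[0-9a-f]{64}\Z")


def unpinned(image_refs):
    """Hypothetical helper: return the references that lack a digest."""
    return [ref for ref in image_refs if not DIGEST_SUFFIX.search(ref)]


# Placeholder references; the all-zero digest is not a real image.
refs = [
    "registry.example.com/ci-runner:latest",
    "registry.example.com/ci-runner:1.2",
    "registry.example.com/ci-runner@sha256:" + "0" * 64,
]

for ref in unpinned(refs):
    print(f"not pinned: {ref}")
# not pinned: registry.example.com/ci-runner:latest
# not pinned: registry.example.com/ci-runner:1.2
```

The versioned tag is flagged too, because a tag can be re-pushed to point at different content while a digest cannot.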