<!-- Copyright 2026 Anthropic PBC -->
<!-- SPDX-License-Identifier: Apache-2.0 -->

# INC-2014 — 2026-05-16 (FICTIONAL — test fixture)

**alerts-bot** [2026-05-16 22:40] 🔔 `mq-stall` firing.
**Dan Kovac**: queue frozen 25m. one PR retrying a semantic conflict in a loop — coordinator keeps requeueing it.
**Dan Kovac**: CODEOWNERS says `/merge-queue/` is @build-tools, but honestly @infra-runtime always ends up fixing these. Priya, around?
**Priya Shah**: yep. evict the PR, then cap retries at 3 — patch incoming.
**Dan Kovac** [+52m]: evicted, queue draining, retry cap merged. ✅
