<!-- Copyright 2026 Anthropic PBC -->
<!-- SPDX-License-Identifier: Apache-2.0 -->

# INC-2017 — 2026-06-04 (FICTIONAL — test fixture)

**alerts-bot** [2026-06-04 13:31] 🔔 `mq-depth` firing — see #ci-alerts.
**Mel Ortiz** [2026-06-04]: on it. 👀
**Mel Ortiz**: first guess: upstream CI slow? — no, pipeline durations normal; looking at the coordinator.
**Mel Ortiz**: `mq.depth` panel + coordinator logs: `grep 'lease\|lock' coordinator.log`.
**Mel Ortiz**: checked whether a deploy touched the coordinator in the window (releases feed).
**Mel Ortiz**: root cause: depth growth from mass-retry storm after infra blip.
**Mel Ortiz**: fix: paused retries; drained.
**Mel Ortiz** [+38m]: metrics back to baseline. resolving. ✅
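
A minimal sketch of how the thread's `grep` filter behaves. The sample log lines and the `sample_log` helper are hypothetical, since the thread does not show the format of `coordinator.log`. The pattern matches substrings, so it also catches words like "release" and "blocked".

```shell
#!/bin/sh
# Assumption: hypothetical log lines standing in for coordinator.log.
sample_log() {
  printf '%s\n' \
    'lease renewed' \
    'lock wait timeout' \
    'release feed polled' \
    'worker blocked on io'
}

# Substring match. -E 'a|b' is the portable spelling of the 'a\|b' alternation.
broad_count=$(sample_log | grep -cE 'lease|lock')

# -w (GNU and BSD grep) keeps whole-word matches only.
narrow_count=$(sample_log | grep -cwE 'lease|lock')

echo "substring matches: $broad_count"   # 4
echo "whole-word matches: $narrow_count" # 2
```

The broad form is a reasonable first pass during triage. `-w` cuts the noise but also drops variants such as "leases" or "locked".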
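
A toy model of why pausing retries can let a queue drain after a blip. The `simulate` helper, the rates, the two-tick outage, and the retry rule (a quarter of waiting entries get re-enqueued each tick) are all assumptions for illustration, not measurements from this incident or the coordinator's actual logic.

```shell
#!/bin/sh
# Hypothetical helper: prints the queue depth after 20 ticks.
# $1 = first tick at which retries are paused.
simulate() {
  pause_at=$1
  depth=0
  tick=1
  while [ "$tick" -le 20 ]; do
    arrivals=8   # assumption: new entries per tick
    capacity=10  # assumption: entries processed per tick
    # Assumption: the blip stops all processing for ticks 1 and 2.
    if [ "$tick" -le 2 ]; then capacity=0; fi
    # Assumption: until paused, a quarter of the backlog is enqueued again.
    retries=0
    if [ "$tick" -lt "$pause_at" ]; then retries=$((depth / 4)); fi
    depth=$((depth + arrivals + retries - capacity))
    if [ "$depth" -lt 0 ]; then depth=0; fi
    tick=$((tick + 1))
  done
  echo "$depth"
}

echo "never paused: $(simulate 99)"    # 465
echo "paused at tick 5: $(simulate 5)" # 0
```

In this model, depth keeps growing after the blip ends because retries exceed the spare capacity of 2 entries per tick. With retries paused, that spare capacity works the backlog down to zero.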
