<!-- Copyright 2026 Anthropic PBC -->
<!-- SPDX-License-Identifier: Apache-2.0 -->

# INC-2018 — 2026-06-09 (FICTIONAL — test fixture)

**alerts-bot** [2026-06-09 08:38] 🔔 `mq-depth` firing — see #ci-alerts.
**Priya Shah** [2026-06-09]: on it. 👀
**Priya Shah**: `mq.depth` panel + coordinator logs: `grep 'lease\|lock' coordinator.log`.
**Priya Shah**: checked whether a deploy touched the coordinator in the window (releases feed).
**Priya Shah**: root cause: slow drain overnight; capacity dip.
**Priya Shah**: fix: noted; auto-recovered.
**Priya Shah** [+12m]: metrics back to baseline. resolving. ✅
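
The `grep 'lease\|lock'` search in the thread matches substrings, so it can also pick up words like `release` and `clock`. A minimal sketch of that effect, assuming a `grep` that supports `-w` (GNU and BSD do). The sample lines, their format, and the variable names are hypothetical, not taken from `coordinator.log`.

```shell
# ASSUMPTION: hypothetical sample lines, not real coordinator output.
log=$(mktemp)
cat > "$log" <<'EOF'
08:30 lease renewed
08:31 lock acquired
08:32 release check ok
08:33 clock sync ok
08:34 heartbeat ok
EOF

# Substring match, like the thread's pattern (-E alternation instead of \|).
# Also counts the "release" and "clock" lines.
broad=$(grep -cE 'lease|lock' "$log")

# Whole-word match: counts only lines with "lease" or "lock" as a full word.
narrow=$(grep -cwE 'lease|lock' "$log")

echo "broad=$broad narrow=$narrow"   # prints "broad=4 narrow=2"
rm -f "$log"
```

`-E` is used because POSIX defines alternation for extended regular expressions, while `\|` in a basic one relies on an extension such as GNU's. `-w` cuts noise but also drops forms like `leased` or `locks`, so the broad pattern may be the safer first pass.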
