<!-- Copyright 2026 Anthropic PBC -->
<!-- SPDX-License-Identifier: Apache-2.0 -->

# INC-2020 — 2026-06-21 (FICTIONAL — test fixture)

**alerts-bot** [2026-06-21 16:52] 🔔 `mq-depth` firing — see #ci-alerts.
**Dan Kovac** [2026-06-21]: on it. 👀
**Dan Kovac**: `mq.depth` panel + coordinator logs: `grep 'lease\|lock' coordinator.log`.
**Dan Kovac**: checked whether a deploy touched the coordinator in the window (releases feed).
**Dan Kovac**: root cause: depth: serialized giant PR again.
**Dan Kovac**: fix: split batches.
**Dan Kovac** [+20m]: metrics back to baseline. resolving. ✅
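
The log check in the thread can be sketched as two reusable helpers. This is a minimal sketch: the function names `lease_lock_lines` and `lease_lock_words` are hypothetical, and only the `lease`/`lock` pattern and the `coordinator.log` file name come from the thread. The first helper swaps `\|` (a GNU extension to basic regular expressions) for the portable `-E` form; the second is an assumed stricter variant.

```shell
# Hypothetical helper: same match as the thread's grep, written as an
# extended regex, with each hit prefixed by its line number (-n).
lease_lock_lines() {
    grep -nE 'lease|lock' "$1"
}

# Hypothetical stricter variant: whole words only (-w, supported by GNU
# and BSD grep), so substrings in "release" or "clock" no longer match.
lease_lock_words() {
    grep -nwE 'leases?|locks?' "$1"
}
```

Usage would look like `lease_lock_words coordinator.log`. The broad form is the safer first pass, because `-w` treats underscores as word characters and would skip a token such as `lease_id`.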

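The thread does not say how the batches were split. One possible reading is a greedy split by size, sketched here under stated assumptions: the `split_batches` name, the `<pr-id> <size>` input format, the size cap, and the sample PR names and sizes are all hypothetical.

```shell
# Hypothetical helper: reads "<pr-id> <size>" lines on stdin (assumed format)
# and prints one batch per line, preserving input order.
# $1 is an assumed cap on the total size of a batch.
split_batches() {
    awk -v cap="$1" '
        {
            # Close the current batch if this PR would push it past the cap.
            if (n > 0 && total + $2 > cap) {
                print batch
                batch = ""; total = 0; n = 0
            }
            batch = (n > 0 ? batch " " : "") $1
            total += $2
            n++
        }
        # Flush the last open batch.
        END { if (n > 0) print batch }
    '
}

# Illustrative input only; names and sizes are made up.
printf '%s\n' 'pr-a 100' 'pr-b 200' 'pr-giant 5000' 'pr-c 50' | split_batches 500
# prints three batches: "pr-a pr-b", "pr-giant", "pr-c"
```

A PR larger than the cap always lands in a batch of its own. Whether that drains the queue faster depends on how the coordinator schedules batches, which the thread does not describe.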