<!-- Copyright 2026 Anthropic PBC -->
<!-- SPDX-License-Identifier: Apache-2.0 -->

# INC-2021 — 2026-05-08 (FICTIONAL — test fixture)

**alerts-bot** [2026-05-08 02:10] 🔔 `runner-capacity` firing — see #ci-alerts.
**Priya Shah** [2026-05-08]: on it. 👀
**Priya Shah**: first guess: cloud quota? no, quota dashboard is green; checking the autoscaler itself.
**Priya Shah**: `runner.available` by pool; autoscaler logs; `kubectl get nodes | grep NotReady` (read-only).
**Priya Shah**: checked node image / driver versions against last known good.
**Priya Shah**: root cause: autoscaler stuck; agents not joining after cloud API errors.
**Priya Shah**: fix: restarted autoscaler.
**Priya Shah** [+39m]: metrics back to baseline. resolving. ✅
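
The read-only `kubectl get nodes | grep NotReady` check from the thread could be scripted roughly as follows. This is a minimal sketch, not what was run during the incident. It assumes the default `kubectl get nodes` table layout (`NAME` in the first column, `STATUS` in the second), and the helper names `not_ready_nodes` and `fetch_nodes` are hypothetical.

```python
import subprocess


def not_ready_nodes(kubectl_output: str) -> list[str]:
    """Hypothetical helper: return names of nodes whose STATUS includes NotReady."""
    names = []
    for line in kubectl_output.splitlines():
        fields = line.split()
        # Skip blank or short lines and the header row.
        if len(fields) < 2 or fields[0] == "NAME":
            continue
        # Assumption: column 2 is STATUS. It may be comma-joined,
        # e.g. "NotReady,SchedulingDisabled" for a cordoned node.
        if "NotReady" in fields[1].split(","):
            names.append(fields[0])
    return names


def fetch_nodes() -> str:
    """Hypothetical helper: run the read-only listing (needs kubectl and cluster access)."""
    result = subprocess.run(
        ["kubectl", "get", "nodes"], capture_output=True, text=True, check=True
    )
    return result.stdout
```

Usage would be `not_ready_nodes(fetch_nodes())`. Unlike a plain `grep`, which matches anywhere on the line, this looks only at the status column and returns bare node names.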
