<!-- Copyright 2026 Anthropic PBC -->
<!-- SPDX-License-Identifier: Apache-2.0 -->

# INC-2023 — 2026-05-21 (FICTIONAL — test fixture)

**alerts-bot** [2026-05-21 02:24] 🔔 `runner-capacity` firing — see #ci-alerts.
**Dan Kovac** [2026-05-21]: on it. 👀
**Dan Kovac**: `runner.available` by pool; autoscaler logs; `kubectl get nodes | grep NotReady` (read-only).
**Dan Kovac**: checked node image / driver versions against last known good.
**Dan Kovac**: root cause: node pool exhausted during release week.
**Dan Kovac**: fix: scaled pool.
**Dan Kovac** [+28m]: metrics back to baseline. resolving. ✅
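
The two node checks in the thread (`NotReady` nodes, versions vs. last known good) could be scripted roughly as follows. This is a minimal read-only sketch, not what Dan ran: the helper names `not_ready_nodes` and `version_drift` and the variable `GOOD_IMAGE` are hypothetical, and using `.status.nodeInfo.osImage` as a stand-in for "node image" is an assumption.

```shell
# Hypothetical helper. Reads `kubectl get nodes --no-headers` output on stdin
# and prints the name of each node whose STATUS (column 2) contains NotReady.
# Unlike a plain grep, it ignores matches in other columns.
not_ready_nodes() {
  awk '$2 ~ /NotReady/ { print $1 }'
}

# Hypothetical helper. Reads "<node> <version...>" lines on stdin and prints
# "<node>: <version>" for each node that differs from the baseline in $1.
version_drift() {
  awk -v good="$1" '{
    name = $1
    $1 = ""             # drop the node name; the version may contain spaces
    sub(/^ +/, "")      # trim the separator left by the emptied field
    if (($0 "") != (good "")) print name ": " $0   # force a string comparison
  }'
}

# Usage against a cluster. Assumptions: GOOD_IMAGE holds the last known good
# value, and osImage is an adequate stand-in for the node image.
#   kubectl get nodes --no-headers | not_ready_nodes
#   kubectl get nodes --no-headers \
#     -o custom-columns=NAME:.metadata.name,IMAGE:.status.nodeInfo.osImage |
#     version_drift "$GOOD_IMAGE"
```

Both helpers only filter stdin, so they cannot change cluster state. The thread doesn't say where driver versions were read from; any source that emits `<node> <version>` lines could be piped into `version_drift`.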
