<!-- Copyright 2026 Anthropic PBC -->
<!-- SPDX-License-Identifier: Apache-2.0 -->

# INC-2024 — 2026-05-28 (FICTIONAL — test fixture)

**alerts-bot** [2026-05-28 08:31]: 🔔 `runner-orphans` firing, see #ci-alerts.
**Priya Shah** [2026-05-28]: on it. 👀
**Priya Shah**: `runner.available` by pool; autoscaler logs; `kubectl get nodes | grep NotReady` (read-only).
**Priya Shah**: checked node image / driver versions against last known good.
**Priya Shah**: root cause: orphaned agents accumulating slowly.
**Priya Shah**: fix: reaped; fixed teardown.
**Priya Shah** [+16m]: metrics back to baseline. resolving. ✅
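
A rough sketch of what the read-only checks in this thread could look like as filters: NotReady nodes, image / driver drift from last known good, and orphan detection. It is not what was actually run. The function names, node / agent / job IDs, version strings, and the input layouts for the drift and orphan checks are all hypothetical, and it assumes "orphaned" means an agent whose owning job is no longer live.

```shell
# Hypothetical helpers. Each one only reads stdin and prints names.

# Input: default `kubectl get nodes` table (header row, STATUS in column 2).
# The regex also matches statuses like "NotReady,SchedulingDisabled".
not_ready_nodes() {
  awk 'NR > 1 && $2 ~ /NotReady/ { print $1 }'
}

# Assumed input: "node image driver" per line.
# $1 = last known good image, $2 = last known good driver.
# Appending "" forces string comparison, so 1.10 and 1.1 count as different.
drifted_nodes() {
  awk -v image="$1" -v driver="$2" \
    '($2 "") != (image "") || ($3 "") != (driver "") { print $1 }'
}

# Assumed input: "agent job" per line. $1 = space-separated live job IDs.
# Assumption: an agent is orphaned when its job is not in the live set.
orphaned_agents() {
  awk -v live="$1" '
    BEGIN { n = split(live, ids, " "); for (i = 1; i <= n; i++) alive[ids[i]] = 1 }
    !($2 in alive) { print $1 }'
}

# Made-up sample data standing in for live cluster output.
printf '%s\n' 'NAME STATUS ROLES AGE VERSION' \
  'node-a Ready <none> 9d v1.30.1' \
  'node-b NotReady <none> 9d v1.30.1' | not_ready_nodes
# prints: node-b

printf '%s\n' 'node-a img-7 1.10' 'node-b img-7 1.1' | drifted_nodes img-7 1.10
# prints: node-b

printf '%s\n' 'agent-1 job-1' 'agent-2 job-9' | orphaned_agents 'job-1 job-2'
# prints: agent-2
```

Against a real cluster the first check would be `kubectl get nodes | not_ready_nodes`. The helpers only list candidates, so the list can be reviewed before anything is reaped.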
