<!-- Copyright 2026 Anthropic PBC -->
<!-- SPDX-License-Identifier: Apache-2.0 -->

# INC-2025 — 2026-06-05 (FICTIONAL — test fixture)

**alerts-bot** [2026-06-05 14:38] 🔔 `runner-capacity` firing — see #ci-alerts.
**Mel Ortiz** [2026-06-05]: on it. 👀
**Mel Ortiz**: first guess: cloud quota? — no, quota dashboard green; checking the autoscaler itself.
**Mel Ortiz**: `runner.available` by pool; autoscaler logs; `kubectl get nodes | grep NotReady` (read-only).
**Mel Ortiz**: checked node image / driver versions against last known good.
**Mel Ortiz**: root cause: kernel update broke cgroup limits on one pool.
**Mel Ortiz**: fix: rolled back node image.
**Mel Ortiz** [+55m]: metrics back to baseline. resolving. ✅
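
The read-only node checks in this thread (`NotReady` nodes, versions against last known good) might be scripted roughly as follows. This is a minimal sketch, not the exact commands run during the incident: the `pool` node label, both function names, and the known-good kernel string are hypothetical, and only the kernel version is compared (not node image or driver versions).

```shell
# Hypothetical helper: count NotReady nodes per pool.
# stdin: `kubectl get nodes -L pool --no-headers` output, where column 2 is
# STATUS and the last column is the (assumed) `pool` label, set on every node.
not_ready_by_pool() {
  awk '$2 ~ /NotReady/ { n[$NF]++ } END { for (p in n) print p, n[p] }' | sort
}

# Hypothetical helper: print nodes whose kernel differs from the known-good one.
# stdin: "NAME KERNEL" rows; $1: known-good kernel version.
kernel_drift() {
  # Appending "" forces a string comparison rather than a numeric one.
  awk -v good="$1" '($2 "") != (good "") { print $1, $2 }'
}

# Usage against a live cluster (read-only; the kernel value is a placeholder):
#   kubectl get nodes -L pool --no-headers | not_ready_by_pool
#   kubectl get nodes --no-headers \
#     -o custom-columns=NAME:.metadata.name,KERNEL:.status.nodeInfo.kernelVersion \
#     | kernel_drift "$KNOWN_GOOD_KERNEL"
```

If the drifted nodes all sit in the pool with the `NotReady` count, that points at the node image rather than quota or the autoscaler.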
