<!-- Copyright 2026 Anthropic PBC -->
<!-- SPDX-License-Identifier: Apache-2.0 -->

# INC-2026 — 2026-06-12 (FICTIONAL — test fixture)

**alerts-bot** [2026-06-12 22:45] 🔔 `runner-capacity` firing — see #ci-alerts.
**Priya Shah** [2026-06-12]: on it. 👀
**Priya Shah**: `runner.available` by pool; autoscaler logs; `kubectl get nodes | grep NotReady` (read-only).
**Priya Shah**: checked node image / driver versions against last known good.
**Priya Shah**: root cause: autoscaler stuck again (cloud API errors).
**Priya Shah**: fix: restart; added retry.
**Priya Shah** [+24m]: metrics back to baseline. resolving. ✅
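
The thread mentions an added retry but not how it works. A minimal sketch of one common approach, assuming the retry wraps the failing cloud API calls: bounded attempts with capped exponential backoff and full jitter. The technique, the names (`CloudAPIError`, `call_with_retry`, `flaky_call`), and all limits and delays are hypothetical, not the change actually shipped for this incident.

```python
import random
import time


class CloudAPIError(Exception):
    """Hypothetical stand-in for a transient cloud API failure."""


def call_with_retry(fn, max_attempts=5, base_delay=1.0, max_delay=30.0,
                    sleep=time.sleep):
    """Hypothetical helper: call fn(), retrying on CloudAPIError.

    The default limits and delays (in seconds) are assumptions.
    """
    if max_attempts < 1:
        raise ValueError("max_attempts must be at least 1")
    for attempt in range(1, max_attempts + 1):
        try:
            return fn()
        except CloudAPIError:
            if attempt == max_attempts:
                # Out of attempts: surface the error to the caller.
                raise
            # Double the ceiling after each failure, capped at max_delay.
            ceiling = min(max_delay, base_delay * 2 ** (attempt - 1))
            # Full jitter: wait a random time between 0 and the ceiling.
            sleep(random.uniform(0, ceiling))


# Hypothetical call that fails twice, then succeeds.
calls = []


def flaky_call():
    calls.append(1)
    if len(calls) < 3:
        raise CloudAPIError("transient failure")
    return "ok"


# Record the delays instead of really sleeping.
delays = []
result = call_with_retry(flaky_call, sleep=delays.append)
print(result, len(calls), len(delays))  # prints: ok 3 2
```

Bounding the attempts matters here: an unbounded retry loop can itself look like a stuck process, while re-raising the final error gives logging or alerting something to act on.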
