<!-- Copyright 2026 Anthropic PBC -->
<!-- SPDX-License-Identifier: Apache-2.0 -->

# INC-2028 — 2026-06-24 (FICTIONAL — test fixture)

**alerts-bot** [2026-06-24 08:10] 🔔 `runner-orphans` firing — see #ci-alerts.
**Dan Kovac** [2026-06-24]: on it. 👀
**Dan Kovac**: `runner.available` by pool; autoscaler logs; `kubectl get nodes | grep NotReady` (read-only).
**Dan Kovac**: checked node image / driver versions against last known good.
**Dan Kovac**: root cause: orphaned agents after spot reclaim.
**Dan Kovac**: fix: reaped.
**Dan Kovac** [+14m]: metrics back to baseline. resolving. ✅
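
The thread doesn't show how the version check or the orphan diagnosis was done. A minimal read-only sketch of both, assuming an agent counts as orphaned when its node is `NotReady` or no longer listed after spot reclaim. The `Node` record, the agent-to-node mapping, both function names, and all sample values are hypothetical, not taken from the incident.

```python
from dataclasses import dataclass


@dataclass(frozen=True)
class Node:
    """Hypothetical node record; the field names are assumptions."""
    name: str
    ready: bool   # False corresponds to a NotReady status
    image: str
    driver: str


def version_drift(nodes: list[Node], good_image: str, good_driver: str) -> list[str]:
    """Names of nodes whose image or driver differs from last known good."""
    return [n.name for n in nodes
            if (n.image, n.driver) != (good_image, good_driver)]


def orphaned_agents(agent_to_node: dict[str, str], nodes: list[Node]) -> list[str]:
    """Agents whose node is not Ready (assumed definition of "orphaned")."""
    ready = {n.name for n in nodes if n.ready}
    # Covers both NotReady nodes and nodes missing from the list entirely.
    return sorted(agent for agent, node in agent_to_node.items()
                  if node not in ready)


# Hypothetical sample data: node-b is NotReady, node-c is no longer listed.
nodes = [
    Node("node-a", True, "img-1", "drv-1"),
    Node("node-b", False, "img-1", "drv-1"),
]
agents = {"agent-1": "node-a", "agent-2": "node-b", "agent-3": "node-c"}

print(version_drift(nodes, "img-1", "drv-1"))  # → []
print(orphaned_agents(agents, nodes))          # → ['agent-2', 'agent-3']
```

The sketch compares agents against the set of Ready nodes rather than the `NotReady` ones, because a node already removed from the cluster would not appear in `kubectl get nodes | grep NotReady` output. It only lists candidates; the reaping step is left out because the thread doesn't say how it was done.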
