<!-- Copyright 2026 Anthropic PBC -->
<!-- SPDX-License-Identifier: Apache-2.0 -->

# INC-2029 — 2026-05-09 (FICTIONAL — test fixture)

**Sam Wu** [2026-05-09 13:20]: is staging… 3 hours behind main? my change from this morning isn't deployed. @ci-oncall
**Dan Kovac**: checking. yeah — staging deploy pipeline stuck since 10:14, nothing alerted.
**Dan Kovac**: kicked the stuck step; catching up now.
**Dan Kovac** [+49m]: staging caught up ✅. note: we have no alert on deploy lag for staging. humans were the alarm today.
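
A minimal sketch of what the missing deploy-lag check could look like, assuming lag is measured as the age of the oldest commit on main that staging has not yet deployed. The function names, the 30-minute threshold, and the idea that a commit landed at exactly 10:14 are hypothetical; only the 10:14 and 13:20 timestamps come from the thread.

```python
from datetime import datetime, timedelta
from typing import Optional

# Assumption: hypothetical threshold; the thread does not specify one.
MAX_LAG = timedelta(minutes=30)


def deploy_lag(oldest_undeployed: Optional[datetime], now: datetime) -> timedelta:
    """Hypothetical helper: age of the oldest commit on main not yet on staging."""
    if oldest_undeployed is None:  # staging is caught up with main
        return timedelta(0)
    return now - oldest_undeployed


def should_alert(oldest_undeployed: Optional[datetime], now: datetime) -> bool:
    """Hypothetical helper: True once the lag exceeds the threshold."""
    return deploy_lag(oldest_undeployed, now) > MAX_LAG


# Assumption: a commit landed on main right when the pipeline stuck (10:14).
stuck_at = datetime(2026, 5, 9, 10, 14)
reported_at = datetime(2026, 5, 9, 13, 20)

print(deploy_lag(stuck_at, reported_at))    # 3:06:00
print(should_alert(stuck_at, reported_at))  # True
```

Measuring from the oldest undeployed commit, rather than from the last successful deploy, keeps the check quiet when main simply has no new commits.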
