<!-- Copyright 2026 Anthropic PBC -->
<!-- SPDX-License-Identifier: Apache-2.0 -->

# INC-2030 — 2026-05-17 (FICTIONAL — test fixture)

**alerts-bot** [2026-05-17 16:52] 🔔 `deploy-error-rate` firing.
**Priya Shah**: error spike traces to release r-4412… which went out at 16:10. alert took 40 minutes to fire — the 5xx climb is visible from 16:12 in the panel.
**Mel Ortiz**: that threshold is way too slack then.
**Priya Shah**: rolling back first. yes — window should be 5m not 30m for this one.
**Priya Shah** [+36m]: rollback done, baseline restored ✅. flag for alert review: `deploy-error-rate` fired 40m late.
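
A minimal sketch of why a 5m window would tend to fire sooner than a 30m one. The thread doesn't show the real `deploy-error-rate` rule, so this assumes it compares a trailing mean of per-minute 5xx rates against a fixed threshold. Only the 5m and 30m windows come from the thread; the function name, the threshold, and every error rate here are hypothetical and are not incident data.

```python
from collections import deque


def minutes_to_fire(rates, onset, window, threshold):
    """Hypothetical rule: fire once the trailing mean exceeds the threshold.

    rates holds one sample per minute, in basis points (100 = 1% 5xx).
    Returns minutes elapsed since onset, or None if the rule never fires.
    """
    recent = deque(maxlen=window)  # oldest sample drops out automatically
    for minute, rate in enumerate(rates):
        recent.append(rate)
        # sum > threshold * window is mean > threshold without float division.
        if len(recent) == window and sum(recent) > threshold * window:
            return minute - onset
    return None


# All values below are assumptions for illustration, not incident data.
BASELINE = 10     # 0.1% 5xx before the bad release
THRESHOLD = 400   # fire above a 4% mean
ONSET = 60        # one hour of healthy samples first

healthy = [BASELINE] * ONSET
step = healthy + [500] * 60                              # instant jump to 5%
ramp = healthy + [BASELINE + 20 * d for d in range(60)]  # climbs 0.2% per minute

for name, series in (("step", step), ("ramp", ramp)):
    for window in (5, 30):
        delay = minutes_to_fire(series, ONSET, window, THRESHOLD)
        print(f"{name}, {window}m window: fires after {delay}m")
# step, 5m window: fires after 3m
# step, 30m window: fires after 23m
# ramp, 5m window: fires after 22m
# ramp, 30m window: fires after 35m
```

Under these assumptions, a sudden jump above the threshold always fires within one window, so a 30m window alone would not account for a 40m delay. A gradual climb toward a slack threshold adds lag that a shorter window only partly removes, which suggests the alert review may need to look at both the window and the threshold.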
