<!-- Copyright 2026 Anthropic PBC -->
<!-- SPDX-License-Identifier: Apache-2.0 -->

# INC-2031 — 2026-06-28 (FICTIONAL — test fixture)

**Jordan Lee** [2026-06-28 02:31] a change that must fail unit tests just merged green — are tests running at all? no alert fired that I can see. @ci-oncall
**Priya Shah** [2026-06-28]: on it. 👀
**Priya Shah**: scoping — failure rate by pipeline for 6h vs yesterday: `sum(ci.test.failures) by (pipeline)`.
**Priya Shah**: timeline check: releases feed + merges to `ci/` paths in the last 2h.
**Priya Shah**: pulled one full failure log from the log store — reading it honestly, not just the summary.
**Priya Shah**: root cause: skip-filter over-match after refactor.
**Priya Shah**: fix: revert filter; count recovered. @Jordan can you do the revert?
**Priya Shah** [+21m]: metrics back to baseline. resolving. ✅
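
The thread does not show the filter itself, so this is a minimal sketch of one way a skip filter can over-match, assuming a regex-based filter. The test paths, both patterns, the trailing-comma bug, the helpers `select_tests` and `count_ok`, and the 0.9 threshold are all hypothetical. It shows a refactored filter skipping every test, and a check on the executed-test count that would flag it.

```python
import re

# Hypothetical test paths; the thread names none.
TESTS = [
    "tests/unit/test_parse.py",
    "tests/unit/test_auth.py",
    "tests/slow/test_soak.py",
]


def select_tests(tests, skip_pattern):
    """Hypothetical helper: keep the tests the skip pattern does not match."""
    skip = re.compile(skip_pattern)
    return [t for t in tests if not skip.search(t)]


def count_ok(executed, baseline, min_ratio=0.9):
    """Hypothetical guard: False if far fewer tests ran than the baseline.

    The 0.9 ratio is an assumed threshold.
    """
    return executed >= baseline * min_ratio


# Assumed original filter: skips only the slow suite.
old_filter = r"^tests/slow/"

# Assumed refactor: the pattern is built from a comma-separated setting.
# The trailing comma adds an empty alternative, which matches every path.
new_filter = "|".join("^tests/slow/,".split(","))

ran_old = select_tests(TESTS, old_filter)  # the two unit tests
ran_new = select_tests(TESTS, new_filter)  # [] (everything is skipped)

guard_old = count_ok(len(ran_old), baseline=len(ran_old))  # True
guard_new = count_ok(len(ran_new), baseline=len(ran_old))  # False
```

Skipped tests cannot fail, so an alert keyed on rising failures would stay quiet in this scenario. That could explain the missing alert, though the thread does not confirm it. Comparing the executed-test count against a baseline catches the drop directly.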
