<!-- Copyright 2026 Anthropic PBC -->
<!-- SPDX-License-Identifier: Apache-2.0 -->

# INC-2032 — 2026-06-29 (FICTIONAL — test fixture)

**alerts-bot** [2026-06-29 22:38] 🔔 `mq-stall` firing — see #ci-alerts.
**Priya Shah** [2026-06-29]: on it. 👀
**Priya Shah**: `mq.depth` panel + coordinator logs: `grep 'lease\|lock' coordinator.log`.
**Priya Shah**: checked whether a deploy touched the coordinator in the window (releases feed).
**Priya Shah**: root cause: queue frozen: stale lease after coordinator deploy.
**Priya Shah**: fix: cleared lease.
**Priya Shah** [+25m]: metrics back to baseline. resolving. ✅
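
The triage steps in this thread could be scripted roughly as follows: search the coordinator log, look for a deploy in the window, and check whether the lease is stale. This is a minimal sketch, not the tooling used in the incident. Only the `lease`/`lock` search terms come from the thread. The function names, the file formats for the releases feed and the lease, and the definition of "stale" (the holder is no longer a live coordinator) are all hypothetical.

```shell
#!/bin/sh
# All function names and file formats below are hypothetical.

# Print line-numbered log lines that mention a lease or lock.
# -E alternation is POSIX; `\|` in a basic regex is an extension (e.g. GNU grep).
# Usage: lease_lines LOGFILE
lease_lines() {
    grep -nE 'lease|lock' "$1"
}

# Print deploys of SERVICE whose timestamp falls within [FROM, TO].
# Assumed feed format, one deploy per line: "YYYY-MM-DDTHH:MM service version".
# Fixed-width timestamps in one time zone sort correctly as plain strings.
# Usage: deploys_in_window FEEDFILE SERVICE FROM TO
deploys_in_window() {
    LC_ALL=C awk -v svc="$2" -v from="$3" -v to="$4" \
        '$2 == svc && $1 >= from && $1 <= to' "$1"
}

# Succeed when the lease holder is missing from the live coordinator list.
# Assumed formats: LEASEFILE holds one holder id, LIVEFILE one id per line.
# Returns 2 if either file is unreadable, so that case is not reported as stale.
# Usage: lease_is_stale LEASEFILE LIVEFILE
lease_is_stale() {
    [ -r "$1" ] && [ -r "$2" ] || return 2
    holder=$(cat "$1")
    ! grep -qxF -- "$holder" "$2"
}
```

The search pattern matches substrings, so words like `release`, `block`, and `clock` also show up in the results. The sketch stops at detection because the thread does not record how the lease was cleared.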
