<!-- Copyright 2026 Anthropic PBC -->
<!-- SPDX-License-Identifier: Apache-2.0 -->

# INC-2033 — 2026-07-01 (FICTIONAL — test fixture)

**alerts-bot** [2026-07-01 15:45] 🔔 `mq-depth` firing — see #ci-alerts.
**Dan Kovac** [2026-07-01]: on it. 👀
**Dan Kovac**: first guess: upstream CI slow? — no, pipeline durations normal; looking at the coordinator.
**Dan Kovac**: `mq.depth` panel + coordinator logs: `grep 'lease\|lock' coordinator.log`.
**Dan Kovac**: checked whether a deploy touched the coordinator in the window (releases feed).
**Dan Kovac**: root cause: depth growth: retry storm.
**Dan Kovac**: fix: paused retries.
**Dan Kovac** [+31m]: metrics back to baseline. resolving. ✅
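
The `grep 'lease\|lock'` step in the thread can be sketched in Python to show which lines it picks up. A minimal sketch, assuming one log entry per line; `matching_lines` and the sample entries are hypothetical and do not reflect the real `coordinator.log` format.

```python
import re

# Same match as grep 'lease\|lock': case-sensitive substring, either term.
PATTERN = re.compile(r"lease|lock")


def matching_lines(lines):
    """Hypothetical helper: keep lines containing 'lease' or 'lock'."""
    return [line for line in lines if PATTERN.search(line)]


# Assumption: made-up entries, not real coordinator output.
sample = ["lease renewed", "lock acquired", "release published", "heartbeat ok"]
hits = matching_lines(sample)
print(hits)  # ['lease renewed', 'lock acquired', 'release published']
```

Because this is a substring match, `release` and `block` also hit. `\|` alternation in a basic regex is a GNU extension; `grep -E 'lease|lock'` is the portable spelling.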

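One way a retry storm can grow depth, and why pausing retries lets it drain, is sketched here as a toy queue model. It assumes retries scale with the backlog; `simulate_depth`, its parameters, and all numbers are hypothetical, not measurements from this incident or the coordinator's actual logic.

```python
def simulate_depth(start, arrivals, capacity, ticks, pause_at=None):
    """Hypothetical model: return depth before the first tick and after each tick."""
    depth = start
    history = [depth]
    for tick in range(ticks):
        paused = pause_at is not None and tick >= pause_at
        # Assumption: while retries are on, half the backlog adds a duplicate entry.
        retries = 0 if paused else depth // 2
        # Depth grows whenever arrivals + retries exceed capacity; floor at zero.
        depth = max(0, depth + arrivals + retries - capacity)
        history.append(depth)
    return history


# Assumption: illustrative rates only (8 in, 10 processed per tick).
history = simulate_depth(start=6, arrivals=8, capacity=10, ticks=14, pause_at=5)
print(history)  # [6, 7, 8, 10, 13, 17, 15, 13, 11, 9, 7, 5, 3, 1, 0]
```

In this model a larger backlog produces more retries, which enlarge the backlog further. Pausing breaks that loop, and the queue then drains only because arrivals alone stay below capacity.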