<!-- Copyright 2026 Anthropic PBC -->
<!-- SPDX-License-Identifier: Apache-2.0 -->

# INC-2034 — 2026-06-30 (FICTIONAL — test fixture)

**alerts-bot** [2026-06-30 22:52] 🔔 `runner-capacity` firing — see #ci-alerts.
**Priya Shah** [2026-06-30]: on it. 👀
**Priya Shah**: `runner.available` by pool; autoscaler logs; `kubectl get nodes | grep NotReady` (read-only).
**Priya Shah**: checked node image / driver versions against last known good.
**Priya Shah**: root cause: autoscaler stuck on cloud API errors.
**Priya Shah**: fix: restart autoscaler.
**Priya Shah** [+26m]: metrics back to baseline. resolving. ✅
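
The two node checks in this thread (finding `NotReady` nodes, and comparing image and driver versions against the last known good) could be scripted roughly as follows. This is a minimal sketch, not what was run during the incident. It assumes input shaped like `kubectl get nodes -o json`, treats `status.nodeInfo.osImage` as the "node image", and assumes the driver version is exposed as a node label. The label key `example.com/driver-version`, the function names, and all sample nodes and versions are hypothetical.

```python
# Hypothetical label key: the thread does not say where driver versions live.
DRIVER_LABEL = "example.com/driver-version"


def not_ready(node_list):
    """Return names of nodes whose Ready condition is present but not "True"."""
    return [
        node["metadata"]["name"]
        for node in node_list["items"]
        for cond in node["status"].get("conditions", [])
        if cond["type"] == "Ready" and cond["status"] != "True"
    ]


def version_drift(node_list, known_good):
    """Map node name -> {field: (expected, actual)} for mismatched fields."""
    drift = {}
    for node in node_list["items"]:
        actual = {
            # Assumption: osImage is what the thread calls the "node image".
            "image": node["status"]["nodeInfo"]["osImage"],
            # None if the hypothetical label is missing, which counts as drift.
            "driver": node["metadata"].get("labels", {}).get(DRIVER_LABEL),
        }
        diff = {k: (known_good[k], v) for k, v in actual.items() if v != known_good[k]}
        if diff:
            drift[node["metadata"]["name"]] = diff
    return drift


def make_node(name, ready, image, driver):
    """Hypothetical helper that builds a minimal node entry for the sample."""
    return {
        "metadata": {"name": name, "labels": {DRIVER_LABEL: driver}},
        "status": {
            "conditions": [{"type": "Ready", "status": ready}],
            "nodeInfo": {"osImage": image},
        },
    }


# Made-up sample data, not taken from the incident.
sample = {"items": [
    make_node("node-a", "True", "image-1", "1.0"),
    make_node("node-b", "False", "image-1", "1.0"),
    make_node("node-c", "Unknown", "image-1", "1.1"),
]}
known_good = {"image": "image-1", "driver": "1.0"}

print(not_ready(sample))                  # ['node-b', 'node-c']
print(version_drift(sample, known_good))  # {'node-c': {'driver': ('1.0', '1.1')}}
```

Both functions only read node data, so the check stays read-only. An empty drift result would suggest looking elsewhere for the cause, such as the autoscaler logs.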
