<!-- Copyright 2026 Anthropic PBC -->
<!-- SPDX-License-Identifier: Apache-2.0 -->

# INC-2035 — 2026-07-02 (FICTIONAL — test fixture)

**alerts-bot** [2026-07-02 08:10] 🔔 `runner-orphans` firing — see #ci-alerts.
**Mel Ortiz** [2026-07-02]: on it. 👀
**Mel Ortiz**: `runner.available` by pool; autoscaler logs; `kubectl get nodes | grep NotReady` (read-only).
**Mel Ortiz**: checked node image / driver versions against last known good.
**Mel Ortiz**: root cause: orphaned agents accumulating.
**Mel Ortiz**: fix: reaped; teardown fix.
**Mel Ortiz** [+13m]: metrics back to baseline. resolving. ✅
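
The read-only checks in this thread could look roughly like the minimal sketch below. Only `kubectl get nodes` and the `NotReady` filter come from the thread. The helper names, input formats, file names, and baseline string are hypothetical, and so is the working definition of an orphan (an agent whose node no longer exists), since the thread doesn't define one.

```shell
#!/bin/sh
# Hypothetical read-only triage helpers. Each one only reads input and prints.

# stdin: default `kubectl get nodes` table (header row, then NAME STATUS ...).
# Prints the name of each node whose STATUS column contains NotReady.
not_ready_nodes() {
  awk 'NR > 1 && $2 ~ /NotReady/ { print $1 }'
}

# $1: last known good version string (hypothetical baseline).
# stdin: assumed "<node> <version...>" lines; the version may contain spaces.
# Prints "<node>: <version>" for each node that differs from the baseline.
version_drift() {
  awk -v want="$1" '{
    node = $1
    $1 = ""           # drop the node name; awk rejoins fields with single spaces
    sub(/^ +/, "")    # trim the leading separator left behind
    if ($0 != want) print node ": " $0
  }'
}

# $1: file with one live node name per line.
# stdin: assumed "<agent> <node>" lines from a hypothetical agent registry export.
# Assumption: an orphan is an agent whose node is not in the live list.
# An empty live-node file yields no output rather than flagging every agent.
orphaned_agents() {
  awk 'NR == FNR { live[$1] = 1; next } !($2 in live) { print $1 }' "$1" -
}

# Example invocations (GOOD_IMAGE, live-nodes.txt, and agents.txt are hypothetical):
#   kubectl get nodes | not_ready_nodes
#   kubectl get nodes --no-headers \
#     -o custom-columns=NAME:.metadata.name,IMAGE:.status.nodeInfo.osImage \
#     | version_drift "$GOOD_IMAGE"
#   orphaned_agents live-nodes.txt < agents.txt
```

`orphaned_agents` only lists candidates, so reaping stays a separate, deliberate step. `version_drift` would work the same way for driver versions, assuming they can be exported as one `<node> <version>` line per node.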
