<!-- Copyright 2026 Anthropic PBC -->
<!-- SPDX-License-Identifier: Apache-2.0 -->

# INC-2036: 2026-05-24 (FICTIONAL, test fixture)

**alerts-bot** [2026-05-24 11:17]: 🔔 `deploy-error-rate` firing; see #ci-alerts.
**Priya Shah** [2026-05-24]: on it. 👀
**Priya Shah**: error rate by release tag; diffed the release against previous; checked canary results in the pipeline.
**Priya Shah**: root cause: config-only deploy flipped feature flag default.
**Priya Shah**: fix: reverted config. @Jordan can you do the revert?
**Priya Shah** [+21m]: metrics back to baseline. resolving. ✅
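
Two of the triage steps in the thread (error rate by release tag, and diffing the release against the previous one) can be sketched roughly as follows. This is a minimal sketch, assuming requests are available as `(tag, is_error)` pairs and each release's config is a flat key/value map; it is not the tooling used in the incident. The helpers `error_rate_by_tag` and `diff_config`, the release tags, the config keys, and all sample values are hypothetical.

```python
from collections import defaultdict


def error_rate_by_tag(requests):
    """Hypothetical helper: map each release tag to its fraction of failed requests."""
    totals = defaultdict(int)
    errors = defaultdict(int)
    for tag, is_error in requests:
        totals[tag] += 1
        if is_error:
            errors[tag] += 1
    return {tag: errors[tag] / totals[tag] for tag in totals}


def diff_config(previous, current):
    """Hypothetical helper: return {key: (old, new)} for every key whose value differs."""
    # Union of keys, so added and removed keys show up too (None on the missing side).
    keys = previous.keys() | current.keys()
    return {
        key: (previous.get(key), current.get(key))
        for key in sorted(keys)
        if previous.get(key) != current.get(key)
    }


# Assumption: made-up tags and traffic, for illustration only.
requests = [
    ("release-a", False),
    ("release-a", False),
    ("release-b", True),
    ("release-b", False),
]

# Assumption: made-up config keys; only the flag default differs between releases.
previous = {"flags.example_feature.default": False, "timeout_s": 30}
current = {"flags.example_feature.default": True, "timeout_s": 30}

print(error_rate_by_tag(requests))  # {'release-a': 0.0, 'release-b': 0.5}
print(diff_config(previous, current))  # {'flags.example_feature.default': (False, True)}
```

Grouping by tag narrows the problem to one release, and the config diff then surfaces a flipped default even when no code changed. Once the config is reverted, the same diff against `previous` should come back empty.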
