<!-- Copyright 2026 Anthropic PBC -->
<!-- SPDX-License-Identifier: Apache-2.0 -->

# INC-2037 — 2026-06-01 (FICTIONAL — test fixture)

**alerts-bot** [2026-06-01 02:24] 🔔 `deploy-error-rate` firing — see #ci-alerts.
**Kai Chen** [2026-06-01]: on it. 👀
**Kai Chen**: first guess: flaky canary? — no, canary genuinely passed; diffing the release.
**Kai Chen**: error rate by release tag; diffed the release against previous; checked canary results in the pipeline.
**Kai Chen**: root cause: canary skipped by pipeline bug; bad build went wide.
**Kai Chen**: fix: rollback; fixed pipeline gate.
**Kai Chen** [+44m]: metrics back to baseline. resolving. ✅
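
A minimal sketch of two technical steps in this thread: grouping error rate by release tag, and one way a pipeline gate could let a skipped canary through. The thread doesn't show the real query or the real bug, so the function names, the `(tag, is_error)` record shape, the status strings, the sample data, and the fail-open explanation are all hypothetical assumptions.

```python
from collections import defaultdict
from typing import Dict, Iterable, Optional, Tuple


def error_rate_by_tag(requests: Iterable[Tuple[str, bool]]) -> Dict[str, float]:
    """Hypothetical helper: fraction of failed requests per release tag."""
    totals: Dict[str, int] = defaultdict(int)
    errors: Dict[str, int] = defaultdict(int)
    for tag, is_error in requests:  # assumed record shape: (tag, is_error)
        totals[tag] += 1
        errors[tag] += int(is_error)
    return {tag: errors[tag] / totals[tag] for tag in totals}


def gate_fail_open(canary_status: Optional[str]) -> bool:
    """Assumed bug shape: blocks only on an explicit failure."""
    return canary_status != "failed"  # "skipped" and None both get through


def gate_fail_closed(canary_status: Optional[str]) -> bool:
    """Assumed fix shape: promotes only on an explicit pass."""
    return canary_status == "passed"  # anything else blocks the rollout


# Made-up sample data with hypothetical tags, not figures from this incident.
sample = [("prev", False)] * 4 + [("new", True)] * 3 + [("new", False)]
rates = error_rate_by_tag(sample)
suspect = max(rates, key=rates.get)  # tag with the highest error rate
```

Under these assumptions, the per-tag breakdown points at the release to diff and roll back, and the fail-closed check treats a canary that never ran the same as one that failed.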
