<!-- Copyright 2026 Anthropic PBC -->
<!-- SPDX-License-Identifier: Apache-2.0 -->

# INC-2038 — 2026-06-08 (FICTIONAL — test fixture)

**alerts-bot** [2026-06-08 08:31] 🔔 `deploy-lag` firing — see #ci-alerts.
**Priya Shah** [2026-06-08]: on it. 👀
**Priya Shah**: error rate by release tag; diffed the release against previous; checked canary results in the pipeline.
**Priya Shah**: root cause: deploy lag on staging branch overnight.
**Priya Shah**: fix: auto-recovered; noted.
**Priya Shah** [+11m]: metrics back to baseline. resolving. ✅
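
The thread names the error-rate-by-release-tag check but not the query behind it. A minimal sketch of one way to compute it, assuming request records are `(release_tag, http_status)` pairs and that any status of 500 or above counts as an error. The function name, tags, and sample records are hypothetical, not data from this incident.

```python
from collections import defaultdict


def error_rate_by_tag(requests):
    """Hypothetical helper: map each release tag to its fraction of failed requests."""
    totals = defaultdict(int)
    errors = defaultdict(int)
    for tag, status in requests:
        totals[tag] += 1
        # Assumption: only server-side failures (status >= 500) count as errors.
        if status >= 500:
            errors[tag] += 1
    # Every tag in `totals` has at least one request, so the divisor is never zero.
    return {tag: errors[tag] / totals[tag] for tag in totals}


# Made-up sample records, for illustration only.
sample = [
    ("previous", 200), ("previous", 200), ("previous", 404), ("previous", 500),
    ("current", 200), ("current", 503),
]
rates = error_rate_by_tag(sample)
print(rates)  # {'previous': 0.25, 'current': 0.5}
```

Comparing rates rather than raw error counts keeps tags with different traffic volumes comparable.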
