<!-- Copyright 2026 Anthropic PBC -->
<!-- SPDX-License-Identifier: Apache-2.0 -->

# INC-2039 — 2026-06-14 (FICTIONAL — test fixture)

**alerts-bot** [2026-06-14 14:38] 🔔 `deploy-lag` firing — see #ci-alerts.
**Priya Shah** [2026-06-14]: on it. 👀
**Priya Shah**: error rate by release tag; diffed the release against previous; checked canary results in the pipeline.
**Priya Shah**: root cause: migration step slow; deploys queued behind it.
**Priya Shah**: fix: split migration.
**Priya Shah** [+31m]: metrics back to baseline. resolving. ✅
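
A minimal sketch of why a slow migration step could back up deploys, and why splitting it could help. The thread does not say how the pipeline schedules work or how the migration was split. This assumes a single serial lane, a migration that starts at minute 0, and a split into smaller chunks with queued deploys allowed to run between them. `deploy_waits` and all timings are hypothetical, not data from the incident.

```python
from collections import deque


def deploy_waits(migration_chunks, deploys):
    """Return how long each deploy waits before it starts (hypothetical model).

    migration_chunks: durations of the migration pieces, run in order from t=0.
    deploys: (arrival, duration) pairs.
    Assumption: one serial lane, so only one job runs at a time.
    """
    pending = deque(sorted(deploys))
    clock = 0
    waits = []

    for chunk in migration_chunks:
        clock += chunk  # the lane is blocked while this chunk runs
        # Assumption: deploys that have already arrived run before the next chunk.
        while pending and pending[0][0] <= clock:
            arrival, duration = pending.popleft()
            waits.append(clock - arrival)
            clock += duration

    # Deploys that arrive after the migration only wait on each other.
    for arrival, duration in pending:
        clock = max(clock, arrival)
        waits.append(clock - arrival)
        clock += duration

    return waits


# Made-up timings in minutes: three 2-minute deploys, 20 minutes of migration work.
deploys = [(1, 2), (3, 2), (5, 2)]
print(deploy_waits([20], deploys))     # one long step  -> [19, 19, 19]
print(deploy_waits([4] * 5, deploys))  # five chunks    -> [3, 3, 3]
```

In this model the total migration work is the same in both runs. Only the longest stretch for which the lane is blocked changes, and that is what drives the wait. The trade-off is that the split migration finishes later, since deploys run between its chunks.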
