<!-- Copyright 2026 Anthropic PBC -->
<!-- SPDX-License-Identifier: Apache-2.0 -->

# INC-2040 — 2026-06-20 (FICTIONAL — test fixture)

**alerts-bot** [2026-06-20 22:45] 🔔 `deploy-error-rate` firing — see #ci-alerts.
**Dan Kovac** [2026-06-20]: on it. 👀
**Dan Kovac**: error rate by release tag; diffed the release against previous; checked canary results in the pipeline.
**Dan Kovac**: root cause: rollback itself failed: schema already migrated.
**Dan Kovac**: fix: fixed-forward.
**Dan Kovac** [+57m]: metrics back to baseline. resolving. ✅
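
Two steps from this thread (error rate per release tag, and rollback vs. fixing forward) could look roughly like the following minimal sketch. It assumes schema versions are increasing integers and that each release declares the range it can run against. `Release`, its fields, both function names, the tags, and the sample values are all hypothetical, not the tooling or data from this incident.

```python
from collections import defaultdict
from dataclasses import dataclass


@dataclass(frozen=True)
class Release:
    """Hypothetical release metadata (assumed shape, not from the incident)."""

    tag: str
    min_schema: int  # assumption: oldest schema version this release supports
    max_schema: int  # assumption: newest schema version this release supports


def error_rate_by_tag(requests):
    """Hypothetical helper: map each tag to its fraction of failed requests.

    `requests` is an iterable of (release_tag, failed) pairs.
    """
    totals = defaultdict(int)
    errors = defaultdict(int)
    for tag, failed in requests:
        totals[tag] += 1
        errors[tag] += int(failed)
    return {tag: errors[tag] / totals[tag] for tag in totals}


def recovery_plan(previous, live_schema):
    """Hypothetical helper: roll back only if the old release supports the live schema."""
    if previous.min_schema <= live_schema <= previous.max_schema:
        return "rollback"
    # The live schema is outside what the previous release supports.
    return "fix-forward"


# Made-up sample values, for illustration only.
sample = [("previous", False)] * 4 + [("current", True), ("current", False)]
rates = error_rate_by_tag(sample)
print(rates)  # {'previous': 0.0, 'current': 0.5}

previous = Release(tag="previous", min_schema=1, max_schema=2)
plan = recovery_plan(previous, live_schema=3)
print(plan)  # fix-forward
```

Under these assumptions, comparing the live schema version with the previous release's supported range would flag an unsafe rollback before it is attempted.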
