<!-- Copyright 2026 Anthropic PBC -->
<!-- SPDX-License-Identifier: Apache-2.0 -->

# INC-2041 — 2026-07-03 (FICTIONAL — test fixture)

**alerts-bot** [2026-07-03 02:52] 🔔 `deploy-error-rate` firing — see #ci-alerts.
**Priya Shah** [2026-07-03]: on it. 👀
**Priya Shah**: first guess: flaky canary? — no, canary genuinely passed; diffing the release.
**Priya Shah**: error rate by release tag; diffed the release against previous; checked canary results in the pipeline.
**Priya Shah**: root cause: error spike post-release; canary missed it (too small sample).
**Priya Shah**: fix: rolled back.
**Priya Shah** [+29m]: metrics back to baseline. resolving. ✅
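
The per-release-tag breakdown mentioned in the thread could look roughly like this minimal sketch. It assumes requests are available as `(release_tag, is_error)` pairs; the function name, the tag names, and the counts are hypothetical and do not come from the incident.

```python
from collections import defaultdict


def error_rate_by_tag(requests):
    """Hypothetical helper: map each release tag to its fraction of failed requests."""
    totals = defaultdict(int)
    errors = defaultdict(int)
    for tag, is_error in requests:  # assumed input shape: (release_tag, is_error)
        totals[tag] += 1
        if is_error:
            errors[tag] += 1
    return {tag: errors[tag] / total for tag, total in totals.items()}


# Made-up traffic for illustration only: 100 requests per tag.
sample = (
    [("previous", False)] * 99 + [("previous", True)] * 1
    + [("current", False)] * 90 + [("current", True)] * 10
)
rates = error_rate_by_tag(sample)
print(rates)  # {'previous': 0.01, 'current': 0.1}
```

Comparing rates rather than raw error counts keeps tags with different traffic volumes comparable.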
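
A rough sketch of why a small canary sample can pass a bad release. It assumes requests fail independently at a fixed rate `p` and that the canary fails on its first error, so `n` requests all succeed with probability `(1 - p) ** n`. The thread does not describe the canary's actual pass criteria; the model, function names, and numbers here are hypothetical.

```python
import math


def miss_probability(p, n):
    """Hypothetical model: chance that n independent requests show zero errors at rate p."""
    return (1 - p) ** n


def min_sample_size(p, max_miss):
    """Smallest n with (1 - p) ** n <= max_miss, for 0 < p < 1 and 0 < max_miss < 1."""
    # Take logs of both sides; dividing by the negative log(1 - p) flips the inequality.
    return math.ceil(math.log(max_miss) / math.log(1 - p))


# Assumed values for illustration: 1% error rate, 50-request canary, 5% tolerated miss chance.
print(f"{miss_probability(0.01, 50):.3f}")  # 0.605
print(min_sample_size(0.01, 0.05))          # 299
```

Under these assumptions, a 50-request canary passes the bad release about 60% of the time, even with nothing flaky about it.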
