<!-- Copyright 2026 Anthropic PBC -->
<!-- SPDX-License-Identifier: Apache-2.0 -->

# INC-2042 — 2026-07-05 (FICTIONAL — test fixture)

**alerts-bot** [2026-07-05 10:10] 🔔 `deploy-lag` firing — see #ci-alerts.
**Kai Chen** [2026-07-05]: on it. 👀
**Kai Chen**: error rate by release tag; diffed the release against previous; checked canary results in the pipeline.
**Kai Chen**: root cause: deploy lag: migration contention.
**Kai Chen**: fix: reordered.
**Kai Chen** [+27m]: metrics back to baseline. resolving. ✅
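
The thread doesn't say which tooling produced the error rate by release tag. A minimal sketch of that triage step, assuming each request is a `(release_tag, http_status)` pair and any 5xx status counts as an error; the function name, tags, and sample data are all hypothetical, not taken from the incident.

```python
from collections import Counter


def error_rate_by_release(requests):
    """Return {release_tag: fraction of requests that failed}.

    Hypothetical helper. Assumes (release_tag, http_status) pairs
    and treats any 5xx status as an error.
    """
    totals = Counter()
    errors = Counter()
    for tag, status in requests:
        totals[tag] += 1
        if 500 <= status <= 599:
            errors[tag] += 1
    # Counter yields 0 for missing keys, so error-free tags get a rate of 0.0.
    return {tag: errors[tag] / count for tag, count in totals.items()}


# Hypothetical sample data, not real incident metrics.
sample = [
    ("previous", 200), ("previous", 200), ("previous", 404), ("previous", 200),
    ("current", 200), ("current", 503), ("current", 200), ("current", 500),
]
rates = error_rate_by_release(sample)
print(rates)  # {'previous': 0.0, 'current': 0.5}
```

Comparing rates rather than raw counts keeps the two tags comparable when they serve different amounts of traffic, as can happen while a deploy is lagging.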
