<!-- Copyright 2026 Anthropic PBC -->
<!-- SPDX-License-Identifier: Apache-2.0 -->

# INC-2044 — 2026-05-20 (FICTIONAL — test fixture)

**Mel Ortiz** [2026-05-20 10:17]: code-host webhooks delayed org-wide; provider status page shows an incident on their side. waiting it out.
**Mel Ortiz** [2026-05-20 12:05]: merges flowing again, channel's been quiet 2h — calling this over.
**Mel Ortiz** [2026-05-20 16:20]: it's back — webhook *delivery* this time. merges were fine the whole time; merges were never the thing to watch. their delivery pipe degraded separately.
**Kai Chen**: so "merges flowing" never proved delivery was healthy — different path.
**Mel Ortiz** [+90m from relapse]: provider resolved both. ✅ lesson: a healthy proxy proves only the path it measures — we cleared this on merge health while the actual symptom was webhook delivery.
