<!-- Copyright 2026 Anthropic PBC -->
<!-- SPDX-License-Identifier: Apache-2.0 -->

# INC-2045 — 2026-06-03 (FICTIONAL — test fixture)

**alerts-bot** [2026-06-03 08:31]: 🔔 `cert-expiry` firing, see #ci-alerts.
**Dan Kovac** [2026-06-03]: on it. 👀
**Dan Kovac**: first guess: one of our usual four? — no, none match; going first-principles.
**Dan Kovac**: poked around — this one didn't match our usual patterns.
**Dan Kovac**: root cause: cert expiry warning on internal CI dashboard.
**Dan Kovac**: fix: rotated cert.
**Dan Kovac** [+18m]: metrics back to baseline. resolving. ✅
