<!-- Copyright 2026 Anthropic PBC -->
<!-- SPDX-License-Identifier: Apache-2.0 -->

# INC-2047 — 2026-06-27 (FICTIONAL — test fixture)

**Sam Wu** [2026-06-27 08:45]: docs build is red on main since this morning. no alert fired that I can see. @ci-oncall
**Kai Chen** [2026-06-27]: on it. 👀
**Kai Chen**: poked around — this one didn't match our usual patterns.
**Kai Chen**: root cause: docs build broken by markdown lint version.
**Kai Chen**: fix: pinned linter.
**Kai Chen** [+22m]: metrics back to baseline. resolving. ✅
**Kai Chen**: note for next time: dev report
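
The thread doesn't say which linter or package manager was involved, so this is only a minimal sketch of what "pinned" could mean here, assuming the linter is an npm dev dependency declared in `package.json`. The package name `example-md-linter`, the version numbers, and the `is_pinned` helper are all hypothetical. It shows the difference between a floating range, which lets a fresh install pick up a newer release, and an exact version.

```python
import json
import re

# Assumption: the linter is an npm devDependency; this name is hypothetical.
LINTER = "example-md-linter"

# Plain MAJOR.MINOR.PATCH only: ranges (^, ~, *) and tags like "latest" don't match.
EXACT_VERSION = re.compile(r"\d+\.\d+\.\d+")


def is_pinned(package_json: str, name: str = LINTER) -> bool:
    """Hypothetical helper: True if `name` is declared with an exact version."""
    deps = json.loads(package_json).get("devDependencies", {})
    spec = deps.get(name)
    # A missing entry counts as unpinned.
    return spec is not None and EXACT_VERSION.fullmatch(spec) is not None


# Placeholder versions, not the ones from this incident.
floating = '{"devDependencies": {"example-md-linter": "^1.2.3"}}'
pinned = '{"devDependencies": {"example-md-linter": "1.2.3"}}'

print(is_pinned(floating))  # False
print(is_pinned(pinned))    # True
```

A check like this could run as a CI step so the pin doesn't quietly turn back into a range. It only looks at the direct dependency; transitive versions would still need a committed lockfile.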
